# Tool use

Welcome to Anthropic's comprehensive tool use tutorial. Across six lessons, you will learn how to implement tool use in your workflows with Claude, from your first simple tool to a chatbot that uses multiple tools. We recommend starting with the [tool use overview](./01_tool_use_overview.ipynb) and working through the lessons in order, as each one builds on key concepts taught in the previous ones.

## Table of contents
* [Tool use overview](./01_tool_use_overview.ipynb)
* [Your first simple tool](./02_your_first_simple_tool.ipynb)
* [Forcing JSON with tool use](./03_structured_outputs.ipynb)
* [The complete tool use workflow](./04_complete_workflow.ipynb)
* [Tool choice](./05_tool_choice.ipynb)
* [Building a chatbot with multiple tools](./06_chatbot_with_multiple_tools.ipynb)